# Google Calendar
Source: https://claude.com/docs/connectors/google/calendar

Connect Google Calendar so Claude can answer questions about your meetings and availability, and add, change, or delete events for you.

The Google Calendar connector lets Claude answer questions about your meetings, attendees, and availability. Claude can also add, change, or delete events for you and respond to invitations. It's available on [every Claude plan](https://claude.com/pricing): Free, Pro, Max, Ultra, Team, and Enterprise.

> [!NOTE]
>
> With some settings, such as the **Auto** permission mode, Claude can change your calendar without asking you first. To approve each change yourself, see [Approve changes to your calendar](#approve-changes-to-your-calendar) before you start.

By the end of this page, you will have connected your Google account and asked Claude a first question about your schedule.

> [!NOTE]
>
> If your organization uses Outlook or Teams calendars, see [Microsoft 365](/docs/connectors/microsoft/365) instead.

## Connect Google Calendar

You connect Google Calendar once from your connector settings, and Claude can then use it in any conversation where you turn the connector on.

**1. Open the Connectors directory**

Go to the [Connectors directory](https://claude.ai/customize/connectors) in claude.ai.

**2. Connect Google Calendar**

Find **Google Calendar** and select it to open its page. Then select **Connect**, **Connect to Claude**, or **Add**, whichever the page shows.

**3. Sign in to Google**

Sign in to your Google account and grant the requested permissions.

When sign-in finishes and you're back in Claude, Google Calendar appears in [the list of your connectors](https://claude.ai/customize/connectors/yours) without a **Connect** button.

On Team and Enterprise plans, Google Calendar doesn't appear in your connector list until an Owner or Primary Owner enables it for your organization. For the full walkthrough, including troubleshooting, see [Get started with connectors](/docs/connectors/getting-started).

## Try the connector

In a conversation, select **+** at the lower left of the message box, find **Google Calendar** under **Connectors** or **Plugins**, and turn it on. Then ask a question about your schedule, or ask Claude to add or change an event. For example, ask Claude:

* What meetings do I have tomorrow?
* When is my next meeting with the product team?
* Do I have any conflicts next week?
* Who's attending the budget review meeting?
* Add a 30-minute budget review to my calendar on Friday at 2 PM

You can follow up in the same conversation to ask about attendees, event timing and duration, or related meetings and patterns.
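
If you want to double-check an answer about conflicts, it helps to pin down what a conflict means. The sketch below uses one common definition: two events conflict when each starts before the other ends. The `find_conflicts` helper, the event fields, and the sample events are hypothetical.

```python
from datetime import datetime
from itertools import combinations


def find_conflicts(events):
    """Hypothetical helper: return title pairs for events whose times overlap."""
    conflicts = []
    for a, b in combinations(events, 2):
        # Assumption: back-to-back events (one ends as the next starts) don't conflict.
        if a["start"] < b["end"] and b["start"] < a["end"]:
            conflicts.append((a["title"], b["title"]))
    return conflicts


# Hypothetical sample events on a single afternoon.
events = [
    {"title": "Budget review",
     "start": datetime(2025, 6, 6, 14, 0), "end": datetime(2025, 6, 6, 14, 30)},
    {"title": "Product sync",
     "start": datetime(2025, 6, 6, 14, 15), "end": datetime(2025, 6, 6, 15, 0)},
    {"title": "One-on-one",
     "start": datetime(2025, 6, 6, 15, 0), "end": datetime(2025, 6, 6, 15, 30)},
]

print(find_conflicts(events))  # [('Budget review', 'Product sync')]
```

Under this definition, the product sync and the one-on-one are back to back, so they don't count as a conflict.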

> [!NOTE]
>
> When Claude adds, changes, or deletes an event, Google Calendar can email its guests. To avoid that, tell Claude not to notify them.
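
For context, Google's public Calendar API controls guest emails with a `sendUpdates` query parameter. The sketch below builds a request URL for creating an event without sending anything. The `build_insert_url` helper is hypothetical.

```python
from urllib.parse import quote, urlencode

BASE_URL = "https://www.googleapis.com/calendar/v3/calendars"


def build_insert_url(calendar_id, notify_guests):
    """Hypothetical helper: build the URL for a Calendar API event insert request."""
    query = urlencode({"sendUpdates": "all" if notify_guests else "none"})
    # Escape the calendar ID, which is often an email address.
    escaped_id = quote(calendar_id, safe="")
    return f"{BASE_URL}/{escaped_id}/events?{query}"


print(build_insert_url("primary", notify_guests=False))
# https://www.googleapis.com/calendar/v3/calendars/primary/events?sendUpdates=none
```

You don't set this yourself when using the connector. Add the instruction to your request instead, for example "Move the budget review to 3 PM and don't notify the guests."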

## Approve changes to your calendar

Once Google Calendar is connected, Claude reads your calendar without asking by default. To approve each change yourself, such as adding or deleting an event, check these settings before you ask for a change:

* **Permission mode**: if your message box has this setting, select **Manual**, which may be labeled **Manually approve**. In Claude for iOS and Android, select **+** to find it. New conversations can start in **Auto**, where Claude can use a **Needs approval** tool without asking unless an automated check flags the action as risky. The check can miss risky actions. If you select **Skip all approvals** in Cowork, you lose that check too.
* **Tool permissions**: go to [your connectors](https://claude.ai/customize/connectors/yours), select **Google Calendar**, and find **Tool permissions**. Tools that make changes start at **Needs approval**. If you select **Always allow**, Claude can use that tool without asking until you select **Needs approval** again. To turn a tool off, select **Blocked**.
* **Scheduled tasks**: each task has its own approval mode, so select **Manual** for a task that uses Google Calendar. If you select **Allow for all scheduled runs** when Claude asks, later runs can use that tool without asking. To undo that, open the scheduled task, set it to **Manual**, and remove any approval under **Always allowed**.

> [!NOTE]
>
> If the message box shows **Chat** and **Cowork**, a conversation you start in **Chat** doesn't have **Permission mode**, and Claude follows the connector's **Tool permissions** there.
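
One way to read how **Permission mode** and **Tool permissions** combine is as a small decision function. This is a minimal sketch, not Claude's actual logic: the `decide` function and its return values are hypothetical, it assumes **Blocked** wins over every mode and that a flagged action in **Auto** leads to a prompt, and it ignores organization limits on Team and Enterprise plans.

```python
def decide(tool_permission, mode=None, flagged_risky=False):
    """Hypothetical model: return "blocked", "ask", or "run" for a calendar change.

    mode=None stands for a conversation with no Permission mode, such as Chat.
    """
    if tool_permission == "Blocked":
        return "blocked"  # Assumption: Blocked overrides every mode.
    if tool_permission == "Always allow":
        return "run"

    # From here on, the tool is at "Needs approval".
    if mode == "Skip all approvals":
        return "run"  # No prompt and no automated check.
    if mode == "Auto":
        # Assumption: a flagged action prompts you. The check can miss risky actions.
        return "ask" if flagged_risky else "run"
    return "ask"  # Manual, or no Permission mode at all.


print(decide("Needs approval", mode="Manual"))  # ask
print(decide("Needs approval", mode="Auto"))    # run
print(decide("Always allow", mode="Manual"))    # run
```

In this model, you're reliably asked only when the tool is at **Needs approval** and the conversation is in **Manual** or has no **Permission mode**, which is why both settings are worth checking.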

On Team and Enterprise plans, an Owner or Primary Owner can limit these choices. On those plans, Claude may still ask before it makes a change, even when a tool is set to **Always allow** or the conversation is in **Auto**.

When Claude asks, read the request and select **Allow once** to approve that change. Claude asks again next time.
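
The difference between **Allow once** and **Allow for all scheduled runs** is whether the approval is remembered. The sketch below models that for a single scheduled task set to **Manual**, assuming the tool is at **Needs approval**. The `ScheduledTask` class, its methods, and the `create_event` tool name are hypothetical.

```python
from dataclasses import dataclass, field


@dataclass
class ScheduledTask:
    """Hypothetical model of one scheduled task's approval state."""
    mode: str = "Manual"
    always_allowed: set = field(default_factory=set)

    def must_ask(self, tool):
        # Models a task in Manual: it asks unless the tool is under "Always allowed".
        return tool not in self.always_allowed

    def respond(self, tool, choice):
        # "Allow once" stores nothing, so the next run asks again.
        if choice == "Allow for all scheduled runs":
            self.always_allowed.add(tool)

    def reset_approvals(self):
        # Set the task to Manual and clear everything under "Always allowed".
        self.mode = "Manual"
        self.always_allowed.clear()


task = ScheduledTask()
task.respond("create_event", "Allow once")  # "create_event" is a made-up tool name
print(task.must_ask("create_event"))  # True
task.respond("create_event", "Allow for all scheduled runs")
print(task.must_ask("create_event"))  # False
task.reset_approvals()
print(task.must_ask("create_event"))  # True
```

In this model, switching a task to **Manual** isn't enough on its own, because an approval under **Always allowed** still applies until you remove it.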

## Privacy and data handling

You authenticate directly with your Google account, and Claude's access follows these rules:

* Claude accesses only data from the Google account you connected
* Claude reads your calendar only when your request calls for it, except in:
  * [Claude Duet](https://support.claude.com/en/articles/17631495-get-started-with-claude-duet), which checks your connected apps every few hours
  * [Claude Meetings](https://support.claude.com/en/articles/18325154-use-claude-meetings) (beta), which also uses your Google Calendar connection and works differently
* Claude retrieves the minimum information needed to answer your question
* Your existing calendar permissions apply, so Claude can search only the calendars you can access
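
To illustrate what a narrow read can look like, the sketch below builds query parameters for Google's public Calendar API that cover one day and return only each event's title and times. The `one_day_query` helper is hypothetical.

```python
from datetime import date, datetime, time, timedelta, timezone


def one_day_query(day, tz=timezone.utc):
    """Hypothetical helper: parameters for listing one day's events."""
    start = datetime.combine(day, time.min, tzinfo=tz)
    end = start + timedelta(days=1)
    return {
        "timeMin": start.isoformat(),  # RFC 3339 timestamp with an offset
        "timeMax": end.isoformat(),
        "singleEvents": "true",        # expand recurring events into instances
        "orderBy": "startTime",
        # Assumption: title and times are enough for "What meetings do I have tomorrow?"
        "fields": "items(summary,start,end)",
    }


params = one_day_query(date(2025, 6, 6))
print(params["timeMin"])  # 2025-06-06T00:00:00+00:00
print(params["timeMax"])  # 2025-06-07T00:00:00+00:00
```

A question about who is attending a meeting would need the attendee list as well, so the minimum depends on what you ask.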

## Next steps

* [Gmail](/docs/connectors/google/gmail): search and analyze your emails
* [Google Drive](/docs/connectors/google/drive): search and read your Drive files
* [Add a connector from the directory](/docs/connectors/getting-started#add-a-connector-from-the-directory): find a connector for another service in the directory and connect it
* [Connectors directory](/docs/connectors/directory): browse verified and community integrations
* [Use Google Workspace connectors](https://support.claude.com/en/articles/10166901-use-google-workspace-connectors): edit Google Docs, Sheets, and Slides live, and find the setup steps for a Google Workspace admin