# Google Drive
Source: https://claude.com/docs/connectors/google/drive

Connect Google Drive so Claude can search, read, and create files, and use Drive files in chats and projects.

The Google Drive connector lets Claude search your Google Drive, read the files it finds, and make changes there, such as creating, sharing, moving, or trashing a file. Google limits what the connector can change, so Claude may not be able to rename, share, move, or trash a file it didn't create. Make those changes in Google Drive.

The connector is available on [every Claude plan](https://claude.com/pricing): Free, Pro, Max, Ultra, Team, and Enterprise.

Google builds and runs the connector, and each person who uses it signs in with their own Google account, so Claude can reach only the files that account can open. Once you connect it, you can turn it on in any Claude conversation and pick Drive files to add to a chat or to a project's knowledge.

> [!NOTE]
>
> In some settings, such as **Auto**, Claude can create files, and share, move, or trash the files it created, without asking you first. To approve each change yourself, see [Approve changes to your files](#approve-changes-to-your-files) before you start.

To get started, [connect Google Drive](#connect-google-drive) and then [try a first question](#try-the-connector).

> [!NOTE]
>
> If you want Claude to search your email or calendar rather than your files, see [Gmail](/docs/connectors/google/gmail) or [Google Calendar](/docs/connectors/google/calendar).

## Connect Google Drive

You connect Google Drive once from your connector settings, and Claude can then use it in any conversation where you turn the connector on.

**1. Open the Connectors directory**

Go to the [Connectors directory](https://claude.ai/customize/connectors) in claude.ai.

**2. Connect Google Drive**

Find **Google Drive** and select it to open its page. Then select **Connect**, **Connect to Claude**, or **Add**, whichever the page shows.

**3. Sign in to Google**

Sign in to your Google account and grant the requested permissions.

When sign-in finishes and you're back in Claude, Google Drive appears in [the list of your connectors](https://claude.ai/customize/connectors/yours) without a **Connect** button.

On Team and Enterprise plans, Google Drive doesn't appear in your connector list until an Owner adds it for your organization. Each member then connects their own Google account. For the full walkthrough, including troubleshooting, see [Get started with connectors](/docs/connectors/getting-started).

## What Claude can read from Drive

With the connector turned on in a conversation, Claude can search your Drive, list your recent files, check a file's details and who it's shared with, and read a file's content. The following table lists the file types Claude can read this way.

| File type | Claude can read it |
| - | - |
| Google Docs | Yes |
| Google Sheets | Yes |
| Google Slides | Yes |
| PDF | Yes |
| Word, Excel, and PowerPoint files | Yes |
| OpenDocument text, spreadsheet, and presentation files | Yes |
| PNG and JPEG images | Yes |

To have Claude read the comments in a Google Doc, Sheet, or Slides file, ask about them in your message.

For a very large file of any type, the content Claude receives can be incomplete.
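
If you keep an inventory of Drive files that records each file's MIME type, you can check it against the file type table before you ask Claude to read something. This is a minimal sketch, not part of the connector: the `LISTED_TYPES` mapping and `listed_as` helper are hypothetical, and for "Word, Excel, and PowerPoint files" the mapping includes only the `.docx`, `.xlsx`, and `.pptx` MIME types.

```python
from typing import Optional

# Hypothetical mapping from MIME type to the matching row of the table.
# For the Office row, this mapping includes only the .docx, .xlsx, and .pptx types.
LISTED_TYPES = {
    "application/vnd.google-apps.document": "Google Docs",
    "application/vnd.google-apps.spreadsheet": "Google Sheets",
    "application/vnd.google-apps.presentation": "Google Slides",
    "application/pdf": "PDF",
    "application/vnd.openxmlformats-officedocument.wordprocessingml.document": "Word",
    "application/vnd.openxmlformats-officedocument.spreadsheetml.sheet": "Excel",
    "application/vnd.openxmlformats-officedocument.presentationml.presentation": "PowerPoint",
    "application/vnd.oasis.opendocument.text": "OpenDocument text",
    "application/vnd.oasis.opendocument.spreadsheet": "OpenDocument spreadsheet",
    "application/vnd.oasis.opendocument.presentation": "OpenDocument presentation",
    "image/png": "PNG image",
    "image/jpeg": "JPEG image",
}


def listed_as(mime_type: str) -> Optional[str]:
    """Return the table label for a MIME type, or None if it isn't in the mapping."""
    return LISTED_TYPES.get(mime_type)


for mime in ("application/pdf", "video/mp4"):
    print(mime, "->", listed_as(mime) or "not in the mapping")
```

A `None` result means only that the mapping doesn't include the type. A match doesn't guarantee complete content, because a very large file can still come through incomplete.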

## Add Drive files to a chat or project

Besides letting Claude search on its own, you can pick specific Drive files yourself. A file you pick is attached to the conversation, or added to a [project](https://support.claude.com/en/articles/9517075-what-are-projects)'s knowledge so every chat in that project can use it. The picker lists your Google Docs, Sheets, and Slides.

> [tab] In a chat
>
> **1. Open the add menu**
>
> In the conversation, select **+** at the lower left of the message box.
>
> **2. Choose Google Drive**
>
> Select **Connectors**, then **Add from Google Drive**. If your menu has no **Connectors** row, select **Plugins**, then **Files**, then **Add from Google Drive** if it's listed.
>
> **3. Pick a file**
>
> Search for the file by name, or select it from the list. If the list has no search box, type the file name into **Search plugins** in the **Plugins** list.
>
> **4. Send your message**
>
> Write your question and send it.
>
> Claude works from a copy of the file made when you pick it, so later edits in Drive don't reach that copy. To use the edited version, add the file again in a later message, or, with the connector [turned on in the conversation](#try-the-connector), ask Claude to read the file from Drive.

> [tab] In a project
>
> You can add Drive files only to a private project. In a project that isn't private, the **Drive** option is dimmed and shows **Only accessible from private projects**. To add a file to a private project's knowledge:
>
> **1. Open the add menu**
>
> Open the project. In the **Files** or **Context** section, select **Add** or the **+** button, whichever you see.
>
> **2. Choose Drive**
>
> Select **Drive**.
>
> **3. Pick a file**
>
> Search for the file, paste its Google Drive URL, or select it from the list.
>
> The file appears in the project's knowledge and is available to Claude in every chat in that project. Its content refreshes from Drive periodically when you open the project.
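
The two ways of adding a file treat later edits differently. This toy model illustrates the difference under stated assumptions: the `DriveFile`, `ChatAttachment`, and `ProjectFile` classes are hypothetical, and an explicit `refresh()` call stands in for the periodic refresh that happens when you open a project.

```python
from dataclasses import dataclass


@dataclass
class DriveFile:
    """Hypothetical stand-in for a file in Google Drive."""
    content: str


class ChatAttachment:
    """Hypothetical chat attachment: copies the content once, when picked."""

    def __init__(self, source: DriveFile) -> None:
        self.content = source.content


class ProjectFile:
    """Hypothetical project file: keeps a link to Drive so it can update."""

    def __init__(self, source: DriveFile) -> None:
        self._source = source
        self.content = source.content

    def refresh(self) -> None:
        # Assumption: one call models one periodic refresh from Drive.
        self.content = self._source.content


brief = DriveFile("draft 1")
in_chat = ChatAttachment(brief)
in_project = ProjectFile(brief)

brief.content = "draft 2"  # someone edits the file in Drive
in_project.refresh()

print(in_chat.content)                # draft 1
print(in_project.content)             # draft 2
print(ChatAttachment(brief).content)  # draft 2, after adding the file again
```

In this model the chat copy never changes, while the project copy lags behind Drive only until its next refresh.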

Claude receives a text version of each file you add to a chat or project:

* **Google Docs**: converted to Markdown, without the images in the document
* **Google Sheets**: converted to CSV, with every tab included
* **Google Slides**: converted to plain text

Google caps exports of Docs, Sheets, and Slides at about 10 MB. For a file over that cap, Claude receives the file's name and details but not its content.
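
The conversion rules and the export cap combine into one decision, sketched here. The `what_claude_receives` function and its return shape are hypothetical, and because the cap is only "about 10 MB", the function takes whether the file is over the cap as an input.

```python
TEXT_FORMATS = {
    "Google Docs": "Markdown",      # images in the document are dropped
    "Google Sheets": "CSV",         # every tab is included
    "Google Slides": "plain text",
}


def what_claude_receives(name: str, kind: str, over_export_cap: bool) -> dict:
    """Hypothetical helper: describe what Claude gets for a picked file."""
    if over_export_cap:
        # Over the cap: the name and details arrive, the content doesn't.
        return {"name": name, "content_format": None}
    return {"name": name, "content_format": TEXT_FORMATS[kind]}


print(what_claude_receives("Q3 budget", "Google Sheets", False))
print(what_claude_receives("Photo deck", "Google Slides", True))
```

Treat sizes close to 10 MB as uncertain rather than relying on an exact number.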

## Try the connector

In a conversation, select **+** at the lower left of the message box, find **Google Drive** under **Connectors** or **Plugins**, and turn it on. Then ask a question that needs your files, or ask Claude to create a file. For example, ask Claude:

* Find the design brief for the onboarding project in my Drive and summarize the open decisions
* Read the Q3 budget spreadsheet and tell me which lines are over plan
* What files have I worked on in the last week?
* Create a file in my Drive with the summary you just wrote

You can follow up in the same conversation to ask about another file or a detail in the same one.

To have Claude edit a Google Doc, Sheet, or Slides file, connect the separate Google Docs, Google Sheets, or Google Slides connector from the [Connectors directory](https://claude.ai/customize/connectors).

## Approve changes to your files

After you connect Google Drive, Claude searches and reads your files without asking by default. To approve each change yourself, such as creating a file or sharing one that Claude created, check these settings before you ask for a change:

* **Permission mode**: if your message box has this setting, select **Manual**, which may be labeled **Manually approve**. In Claude for iOS and Android, select **+** to find it. New conversations can start in **Auto**, where Claude can use a **Needs approval** tool without asking unless an automated check flags the action as risky. The check can miss risky actions. If you select **Skip all approvals** in Cowork, that check doesn't run either.
* **Tool permissions**: go to [your connectors](https://claude.ai/customize/connectors/yours), select **Google Drive**, and find **Tool permissions**. Tools that make changes start at **Needs approval**. If you select **Always allow**, Claude can use that tool without asking until you select **Needs approval** again. To turn a tool off, select **Blocked**.
* **Scheduled tasks**: each task has its own approval mode, so select **Manual** for a task that uses Google Drive. If you select **Allow for all scheduled runs** when Claude asks, later runs can use that tool without asking. To undo that, open the scheduled task, set it to **Manual**, and remove any approval under **Always allowed**.

> [!NOTE]
>
> If the message box shows **Chat** and **Cowork**, a conversation you start in **Chat** doesn't have **Permission mode**, and Claude follows the connector's **Tool permissions** there.

On Team and Enterprise plans, an Owner or Primary Owner can limit these choices. On those plans, Claude may still ask before it makes a change, even with a tool set to **Always allow** or the mode set to **Auto**.

When Claude asks, read the request and select **Allow once** to approve that change. Claude asks again next time.
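
To see how **Permission mode** and **Tool permissions** interact, here is a simplified sketch of the rules in this section. The `outcome` function is hypothetical. It leaves out scheduled tasks and the extra limits on Team and Enterprise plans.

```python
from typing import Optional


def outcome(tool_permission: str, mode: Optional[str],
            flagged_risky: bool = False) -> str:
    """Hypothetical model of whether Claude asks before using a tool.

    mode is None for a conversation that has no Permission mode setting.
    """
    if tool_permission == "Blocked":
        return "tool is off"
    if tool_permission == "Always allow":
        return "runs without asking"

    # From here on, the tool is set to "Needs approval".
    if mode == "Auto":
        return "doesn't run without asking" if flagged_risky else "runs without asking"
    if mode == "Skip all approvals":
        return "runs without asking"  # the risk check is skipped too
    return "asks first"  # Manual, or no Permission mode at all


for mode in ("Manual", "Auto", "Skip all approvals", None):
    print(mode, "->", outcome("Needs approval", mode))
```

In this model, a tool always prompts only when it's set to **Needs approval** and the mode is **Manual** or absent, which is why both settings are worth checking.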

## Reconnect or remove Google Drive

After you add the connector, you manage it from its own page. Go to [your connectors](https://claude.ai/customize/connectors/yours) and select **Google Drive**. From that page you can:

* **Reconnect**: if Claude has lost access to your Google account, the connector's row shows **Reconnect**. Select it and sign in again.
* **Disconnect**: select **Disconnect**, on the page or in its three-dot menu, to sign Claude out of Google. To sign back in later, [connect Google Drive](#connect-google-drive) again.
* **Remove**: open the three-dot menu and select **Remove** to take the connector off your account.

If a reconnection error keeps coming back, select **Disconnect**, then [connect Google Drive](#connect-google-drive) again.

## Next steps

* [Gmail](/docs/connectors/google/gmail): search and analyze your emails
* [Google Calendar](/docs/connectors/google/calendar): access your calendar information
* [Get started with connectors](/docs/connectors/getting-started#manage-or-disconnect-a-connector): set tool permissions and manage any connector
* [Add a connector from the directory](/docs/connectors/getting-started#add-a-connector-from-the-directory): find a connector for another service in the directory and connect it
* [Connectors directory](/docs/connectors/directory): browse verified and community integrations
* [Use Google Workspace connectors](https://support.claude.com/en/articles/10166901-use-google-workspace-connectors): edit Google Docs, Sheets, and Slides live, and find the setup steps for a Google Workspace admin