# Gmail
Source: https://claude.com/docs/connectors/google/gmail

Connect Gmail so Claude can search your email, answer questions, draft, send, reply to, forward, and label email, move it to Trash, or mark it as spam.

The Gmail connector lets Claude search your email and answer questions from what it finds. Claude can also draft, send, reply to, forward, and label email for you, move it to Trash, or mark it as spam. The connector is available on [every Claude plan](https://claude.com/pricing): Free, Pro, Max, Ultra, Team, and Enterprise.

> [!NOTE]
>
> In some settings, such as **Auto**, Claude can send and change email without asking you first. To approve each change yourself, see [Approve changes to your email](#approve-changes-to-your-email) before you start.

By the end of this page, you'll have connected your Google account and asked Claude a first question about your email.

> [!NOTE]
>
> If your organization uses Outlook, see [Microsoft 365](/docs/connectors/microsoft/365) instead.

## Connect Gmail

You connect Gmail once from your connector settings, and Claude can then use it in any conversation where you turn the connector on.

**1. Open the Connectors directory**

Go to the [Connectors directory](https://claude.ai/customize/connectors) in claude.ai.

**2. Connect Gmail**

Find **Gmail** and select it to open its page. Then select **Connect**, **Connect to Claude**, or **Add**, whichever the page shows.

**3. Sign in to Google**

Sign in to your Google account and grant the requested permissions.

When sign-in finishes and you're back in Claude, Gmail appears in [the list of your connectors](https://claude.ai/customize/connectors/yours) without a **Connect** button.

On Team and Enterprise plans, Gmail doesn't appear in your connector list until an Owner or Primary Owner enables it for your organization. For the full walkthrough, including troubleshooting, see [Get started with connectors](/docs/connectors/getting-started).

## Try the connector

In a conversation, select **+** at the lower left of the message box, find **Gmail** under **Connectors** or **Plugins**, and turn it on. Then ask a question that needs your email, or ask Claude to write one. For example, ask Claude:

* What did Sarah say about the project deadline?
* Find emails about the Q4 budget review
* Summarize my conversation with the sales team last week
* Draft an email to the sales team about next week's review

You can follow up in the same conversation to ask Claude for more detail, related threads, or a summary of a longer exchange.

In a chat where [code execution and file creation](https://support.claude.com/en/articles/12111783-create-and-edit-files-with-claude) is turned on, Claude can also read email attachments of up to 12 MB each, unless your organization's settings prevent it. For example, ask Claude to summarize the PDF attached to an email.
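
The three conditions for reading an attachment can be sketched as a single check. This is a rough illustration, not Claude's code or API: the function and parameter names are hypothetical.

```python
# The limit applies to each attachment.
MAX_ATTACHMENT_MB = 12


def can_read_attachment(size_mb: float, code_execution_on: bool, org_allows: bool = True) -> bool:
    """Hypothetical helper: True when all three conditions hold for one attachment."""
    return code_execution_on and org_allows and size_mb <= MAX_ATTACHMENT_MB


# Hypothetical email with two attachments (sizes in MB), each checked on its own.
attachments = {"agenda.pdf": 2, "slides.pdf": 30}
readable = [
    name
    for name, size in attachments.items()
    if can_read_attachment(size, code_execution_on=True)
]
print(readable)  # ['agenda.pdf']
```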

## Approve changes to your email

Once Gmail is connected, Claude searches and reads your email without asking by default. To approve each change yourself, such as sending a message, moving it to Trash, or marking it as spam, check these settings before you ask for a change:

* **Permission mode**: if your message box has this setting, select **Manual**, which can also be labeled **Manually approve**. In Claude for iOS and Android, select **+** to find it. New conversations can start in **Auto**, where Claude can use a **Needs approval** tool without asking unless an automated check flags the action as risky. The check can miss risky actions. If you select **Skip all approvals** in Cowork, that check doesn't run either.
* **Tool permissions**: go to [your connectors](https://claude.ai/customize/connectors/yours), select **Gmail**, and find **Tool permissions**. Tools that make changes start at **Needs approval**. If you select **Always allow**, Claude can use that tool without asking until you select **Needs approval** again. To turn a tool off, select **Blocked**.
* **Scheduled tasks**: each task has its own approval mode, so select **Manual** for a task that uses Gmail. If you select **Allow for all scheduled runs** when Claude asks, later runs can use that tool without asking. To undo that, open the scheduled task, set it to **Manual**, and remove any approval under **Always allowed**.
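
Undoing a scheduled-task approval takes two steps: set the task to **Manual** and remove the approval under **Always allowed**. Here is a minimal sketch of that idea, not Claude's implementation. The class, method, and tool names are hypothetical, and it assumes the tool is set to **Needs approval** and that no automated check flags the action.

```python
from dataclasses import dataclass, field


@dataclass
class ScheduledTask:
    """Hypothetical model of one task's approval state."""

    mode: str = "Manual"
    always_allowed: set = field(default_factory=set)

    def allow_for_all_scheduled_runs(self, tool: str) -> None:
        # Later runs can use this tool without asking.
        self.always_allowed.add(tool)

    def asks_before(self, tool: str) -> bool:
        # Assumption: the tool is at Needs approval and isn't flagged as risky.
        return self.mode == "Manual" and tool not in self.always_allowed


task = ScheduledTask(mode="Auto")
task.allow_for_all_scheduled_runs("send_email")  # hypothetical tool name

task.mode = "Manual"  # step 1: switch the task to Manual
after_mode_change = task.asks_before("send_email")

task.always_allowed.discard("send_email")  # step 2: remove the stored approval
after_removal = task.asks_before("send_email")

print(after_mode_change, after_removal)  # False True
```

In this sketch, switching to **Manual** isn't enough on its own: the task asks again only after the stored approval is removed.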

> [!NOTE]
>
> If the message box shows **Chat** and **Cowork**, a conversation you start in **Chat** doesn't have **Permission mode**, and Claude follows the connector's **Tool permissions** there.

On Team and Enterprise plans, an Owner or Primary Owner can limit these choices. On those plans, Claude can also still ask before it makes a change, even when the tool is set to **Always allow** or the conversation is in **Auto**.
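
One way to read how **Permission mode** and **Tool permissions** combine in a conversation is as an ordered set of checks. This is a simplified sketch of the rules above, not Claude's actual logic. All names in it are hypothetical, and it leaves out the Team and Enterprise case, where Claude can still ask before it makes a change.

```python
from enum import Enum
from typing import Optional


class Mode(Enum):
    MANUAL = "Manual"
    AUTO = "Auto"
    SKIP_ALL = "Skip all approvals"


class Tool(Enum):
    ALWAYS_ALLOW = "Always allow"
    NEEDS_APPROVAL = "Needs approval"
    BLOCKED = "Blocked"


def decide(
    tool: Tool,
    mode: Optional[Mode],  # None models a Chat conversation with no Permission mode
    flagged_risky: bool = False,  # result of the automated check, which can miss actions
) -> str:
    """Return "blocked", "ask", "run", or "flagged"."""
    if tool is Tool.BLOCKED:
        return "blocked"
    if tool is Tool.ALWAYS_ALLOW:
        return "run"
    # From here on, the tool is set to Needs approval.
    if mode is Mode.SKIP_ALL:
        return "run"  # the automated check is skipped too
    if mode is Mode.AUTO:
        return "flagged" if flagged_risky else "run"  # runs without asking unless flagged
    return "ask"  # Manual, or Chat following the tool's own setting


print(decide(Tool.NEEDS_APPROVAL, Mode.MANUAL))  # ask
print(decide(Tool.NEEDS_APPROVAL, Mode.AUTO))  # run
print(decide(Tool.ALWAYS_ALLOW, Mode.MANUAL))  # run
```

With these three tool settings, neither setting is enough on its own: you see a prompt for every change only when the tool stays at **Needs approval** and the conversation is in **Manual** or has no **Permission mode**.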

When Claude asks for approval, read the request and select **Allow once** to approve only that change. Claude asks again before the next one.

## Privacy and data handling

You authenticate directly with your Google account, and Claude's access follows these rules:

* Claude accesses only data from the Google account you connected
* Claude searches your email only when your request calls for it, except in [Claude Duet](https://support.claude.com/en/articles/17631495-get-started-with-claude-duet), which checks your connected apps every few hours
* Claude retrieves the minimum information needed to answer your question
* Your existing Gmail permissions apply, so Claude can search only the email you can access

## Next steps

* [Google Calendar](/docs/connectors/google/calendar): access your calendar information
* [Google Drive](/docs/connectors/google/drive): search and read your Drive files
* [Add a connector from the directory](/docs/connectors/getting-started#add-a-connector-from-the-directory): find a connector for another service in the directory and connect it
* [Connectors directory](/docs/connectors/directory): browse verified and community integrations
* [Use Google Workspace connectors](https://support.claude.com/en/articles/10166901-use-google-workspace-connectors): edit Google Docs, Sheets, and Slides live, and find the setup steps for a Google Workspace admin